# kotlin-lsp

Kotlin language server for Claude Code, providing code intelligence, refactoring, and analysis.

With the plugin enabled and `kotlin-lsp` on your `PATH`, Claude Code can use go-to-definition, find references, hover information, and diagnostics in Kotlin files.

## Supported Extensions
- `.kt`
- `.kts`

## Installation

Install the Kotlin LSP CLI with Homebrew:

```bash
brew install JetBrains/utils/kotlin-lsp
```
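
Because the plugin needs `kotlin-lsp` on your `PATH`, it can help to confirm that the command resolves after installing. A minimal sketch, assuming a POSIX-compatible shell; `check_on_path` is a hypothetical helper, not part of `kotlin-lsp` or the plugin:

```bash
# Hypothetical helper: print what a command name resolves to, or report it as missing.
check_on_path() {
  if resolved=$(command -v "$1"); then
    echo "found: $resolved"
  else
    echo "missing: $1 is not on PATH"
  fi
}

check_on_path kotlin-lsp
```

If the command is reported as missing, check that Homebrew's `bin` directory (typically `$(brew --prefix)/bin`) is on the `PATH` of the shell you start Claude Code from.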

## More Information
- [Kotlin LSP](https://github.com/Kotlin/kotlin-lsp)